# AskUserQuestion HTML previews

Demonstrates HTML previews with the [`AskUserQuestion` tool](https://platform.claude.com/docs/en/agent-sdk/user-input#option-previews-type-script).

Normally, when Claude asks a clarifying question, the user chooses from text labels. With previews, an option can also carry an HTML fragment that the client renders, so the user sees the choice before making it.

The demo runs a branding assistant. Ask it to help brand a new product and Claude walks you through decisions (color palette, typography, vibe) one at a time, rendering each option as a live HTML mockup: sample UI, color swatches, type specimens. Click a card to pick, or type your own answer if none fit.

![Branding assistant showing four HTML preview cards for brand vibe options](screenshot.png)

This is a one-shot demo: one prompt goes in, Claude asks its clarifying questions, then presents a final plan and ends. Claude includes an HTML preview on options where it helps (color palettes, layout choices) and omits it where it wouldn't (yes/no questions, plain text picks). The client renders both cases: a card with a preview box, or a card with only the label and description.

**Stack:** The server is a Node.js HTTP server using the `ws` library for WebSocket communication and `tsx` for TypeScript execution. The client is a React 18 app built with Vite, using DOMPurify to sanitize preview HTML and react-markdown for rendering Claude's text output.

## Prerequisites

- **Node.js 18+**
- **Authentication** via one of:
  - An Anthropic API key ([get one here](https://console.anthropic.com/settings/keys)), or
  - An existing `claude login` session (the SDK runs the Claude CLI, so its stored OAuth credentials work here too)

## Setup

First, install the dependencies:

```bash
npm install
```

Next, set up authentication. **If you've already run `claude login`, skip this step** since the CLI's stored credentials will be picked up automatically.

Otherwise, create a `.env` file from the template:

```bash
cp .env.example .env
```

Then open `.env` and replace the placeholder value with your key.

Finally, start the dev server:

```bash
npm run dev
```

## Try the demo application

Open http://localhost:5173. The prompt field is prefilled with a branding assistant scenario. Click **Run** to start.

Claude will ask a series of clarifying questions, each with a set of preview cards showing rendered HTML mockups (color swatches, type specimens, sample UI). Click a card to pick that option, or type a free-text answer in the input below the cards.

Generating the previews can take a moment since each one is a full HTML fragment; the status line shows progress.

## Files

- [**`server.ts`**](server.ts): Node server. Calls `query()`, maps SDK stream events to status updates, and forwards `AskUserQuestion` to the browser via `canUseTool`.
- [**`client/App.tsx`**](client/App.tsx): React UI. Renders the current question's preview cards and the conversation log. See `QuestionView` for the preview rendering.
- [**`client/useAgentSocket.ts`**](client/useAgentSocket.ts): WebSocket connection, auto-reconnect, and message dispatch.

## How it works

Most of the code handles WebSocket transport, status indicators, markdown rendering, and layout. The parts specific to the preview feature are small and localized:

| Where | What |
|-------|------|
| [`server.ts` options block](server.ts#L90-L97) | `toolConfig.askUserQuestion.previewFormat: "html"` enables previews; `permissionMode: "plan"` and `tools: ["AskUserQuestion"]` make Claude actually use the tool |
| [`server.ts` `canUseTool`](server.ts#L98-L132) | Intercepts `AskUserQuestion`, forwards it to the browser, awaits the pick, returns `{ behavior: "allow", updatedInput: { questions, answers } }` |
| [`client/App.tsx` `QuestionView`](client/App.tsx#L97-L192) | Renders `opt.preview` with `dangerouslySetInnerHTML` + DOMPurify |
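
The `canUseTool` return value in the table is the piece the SDK reads back. Here is a minimal sketch of building it, assuming `answers` maps each question's text to the chosen label. The `Question` type is simplified and `toAllowResult` is a hypothetical helper, not part of the SDK or `server.ts`.

```ts
// Assumed, simplified shape; the SDK's real question type has more fields.
interface Question {
  question: string;
  options: { label: string; description: string; preview?: string }[];
}

// Hypothetical helper: pairs each question with the label the user picked.
function toAllowResult(questions: Question[], picks: string[]) {
  if (picks.length !== questions.length) {
    throw new Error("expected one pick per question");
  }
  // Assumption: answers are keyed by the question text.
  const answers: Record<string, string> = {};
  questions.forEach((q, i) => {
    answers[q.question] = picks[i];
  });
  // The original questions are passed back unchanged alongside the answers.
  return { behavior: "allow" as const, updatedInput: { questions, answers } };
}

const paletteQuestion: Question = {
  question: "Which palette?",
  options: [
    { label: "Warm", description: "Oranges and reds" },
    { label: "Cool", description: "Blues and greens" },
  ],
};

const allowResult = toAllowResult([paletteQuestion], ["Warm"]);
console.log(JSON.stringify(allowResult.updatedInput.answers)); // {"Which palette?":"Warm"}
```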

### SDK configuration

The server sets a custom [`systemPrompt`](server.ts#L73-L89) string that replaces the default Claude Code instructions entirely, turning Claude into a branding assistant. (To keep the defaults and add to them, use the preset form of `systemPrompt` with `append` instead.) It also passes three [options that shape tool behavior](server.ts#L90-L97):

```ts
import type { Options } from "@anthropic-ai/claude-agent-sdk";
const options: Options = {
  permissionMode: "plan",                                     // nudges Claude to ask before acting
  tools: ["AskUserQuestion"],                                 // only this tool is available
  toolConfig: { askUserQuestion: { previewFormat: "html" } }, // lets options carry opt.preview
};
```

`previewFormat: "html"` is the feature being demoed. Without it, options only have `label` and `description`. With it, Claude can fill an option's `preview` field with a styled `<div>` fragment wherever a visual helps (the SDK strips `<script>` and `<style>` tags before your callback sees it).
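
Because `preview` may be missing, the client has to handle both kinds of option. This is a rough sketch of that branch, not the code in `QuestionView`: `QuestionOption`, `previewProps`, and the sample options are hypothetical, and the sanitizer is passed in as a parameter so the snippet runs without a DOM.

```ts
// Assumed, simplified option shape.
interface QuestionOption {
  label: string;
  description: string;
  preview?: string; // HTML fragment, absent when a visual wouldn't help
}

type Sanitize = (html: string) => string;

// Hypothetical helper: returns React props for the preview box,
// or null when the card should show only label and description.
function previewProps(opt: QuestionOption, sanitize: Sanitize) {
  if (!opt.preview) return null;
  // The raw HTML never reaches the DOM without going through the sanitizer.
  return { dangerouslySetInnerHTML: { __html: sanitize(opt.preview) } };
}

// Sample data: inline styles, since <style> tags don't survive.
const visualOption: QuestionOption = {
  label: "Warm",
  description: "Oranges and reds",
  preview: '<div style="background:#e76f51;padding:16px">Aa</div>',
};
const textOption: QuestionOption = { label: "Yes", description: "Include a tagline" };
```

In the browser you would call `previewProps(opt, (html) => DOMPurify.sanitize(html))` and spread a non-null result onto a `<div>`.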

The other two options make Claude actually reach for the tool. `permissionMode: "plan"` puts Claude in a requirements-gathering frame where it naturally asks clarifying questions. `tools: ["AskUserQuestion"]` restricts the toolset to that one tool, so Claude can ask questions or reply in text but cannot take actions like writing files or running commands.
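
To make the replace-versus-`append` choice for `systemPrompt` concrete, here is a small sketch of the two forms. The preset object's `type` and `preset` values are assumptions to check against your SDK version, and `systemPromptFor` is a hypothetical helper.

```ts
// Assumed shape of the systemPrompt option: a plain string or a preset object.
type SystemPrompt =
  | string
  | { type: "preset"; preset: "claude_code"; append?: string };

// Hypothetical helper: picks one of the two forms.
function systemPromptFor(instructions: string, keepDefaults: boolean): SystemPrompt {
  return keepDefaults
    ? { type: "preset", preset: "claude_code", append: instructions } // defaults + yours
    : instructions; // yours only, as this demo does
}

const brandingInstructions = "You are a branding assistant."; // placeholder text
const replaced = systemPromptFor(brandingInstructions, false);
const appended = systemPromptFor(brandingInstructions, true);
```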

### Server-to-browser round trip

The SDK spawns the Claude CLI as a subprocess, so `query()` and its `canUseTool` callback run on the server. This demo connects them to the browser over WebSocket:

1. Browser sends a prompt over WebSocket
2. Server calls [`query()`](server.ts#L69) and starts streaming
3. When Claude calls `AskUserQuestion`, [`canUseTool`](server.ts#L98) fires with the questions (including each `opt.preview` HTML)
4. Server forwards the question to the browser and [stores a promise resolver](server.ts#L121) in a `Map`
5. Browser [renders previews as cards](client/App.tsx#L97-L170) via `dangerouslySetInnerHTML` (sanitized with DOMPurify)
6. User clicks a card (or types a free-text answer); browser sends the label (or the typed text) back
7. Server [resolves the promise](server.ts#L44), `canUseTool` returns the answer in `updatedInput.answers`, SDK continues

```
browser ──prompt──▶ server ──query()──▶ SDK
                              │
                    canUseTool fires with
                    questions[].options[].preview  ◀── HTML fragment
                              │
browser ◀─question── server (awaits...)
   │
  user clicks a card
   │
browser ──answer──▶ server ──resolves canUseTool──▶ SDK continues
```
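
Steps 4 through 7 boil down to parking a promise resolver until the browser replies. This is a minimal sketch of that pattern with the socket reduced to a `send` callback. The function names, the counter-based IDs, and the `type`/`id`/`label` message fields are assumptions for illustration and may differ from `server.ts`.

```ts
type Send = (message: string) => void; // stands in for the WebSocket's send()

// Resolvers for questions that are still waiting on the browser, keyed by ID.
const pending = new Map<string, (label: string) => void>();
let nextId = 0;

// Hypothetical: canUseTool would await this (step 4).
function askBrowser(send: Send, question: unknown): Promise<string> {
  const id = String(nextId++);
  return new Promise<string>((resolve) => {
    pending.set(id, resolve); // store first, so an immediate reply finds it
    send(JSON.stringify({ type: "question", id, question })); // assumed message format
  });
}

// Hypothetical: the socket's message handler would call this (step 7).
// Returns false for anything that isn't an answer to a waiting question.
function handleBrowserMessage(raw: string): boolean {
  const msg = JSON.parse(raw);
  if (msg.type !== "answer") return false;
  const resolve = pending.get(msg.id);
  if (!resolve) return false; // unknown or already answered
  pending.delete(msg.id);
  resolve(msg.label);
  return true;
}

// Simulated browser that picks "Warm" as soon as the question arrives.
const fakeBrowser: Send = (raw) => {
  const { id } = JSON.parse(raw);
  handleBrowserMessage(JSON.stringify({ type: "answer", id, label: "Warm" }));
};

askBrowser(fakeBrowser, { question: "Which palette?" }).then(console.log); // Warm
```

The sketch never settles a promise if the socket drops mid-question, so a fuller version would also reject or re-send pending entries on disconnect.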

The server logs each stream event (`[stream] system/init`, `block: tool_use (AskUserQuestion)`, etc.) so you can watch the flow in the terminal.

## Extend the demo

This demo covers one prompt-to-plan flow. Here are a few ways to build on it using other SDK features.

**Follow-up chat.** Switch to [streaming input](https://platform.claude.com/docs/en/agent-sdk/streaming-vs-single-mode) so the user can keep talking after the final plan: "actually make the purple darker", "show me that with a serif instead". The `canUseTool` handler stays the same; you just change how you feed prompts in.
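
One way to feed prompts in over time is a small queue that WebSocket messages push into and `query()` pulls from. This sketch assumes streaming input accepts an async iterable as `prompt`. `createPromptQueue` is hypothetical, supports a single consumer, and is generic because the exact user message type comes from the SDK.

```ts
// Hypothetical push-to-pull adapter for a single consumer.
function createPromptQueue<T>() {
  const buffered: T[] = [];
  let wake: (() => void) | null = null; // set while the consumer is waiting
  let closed = false;

  const notify = () => {
    const resume = wake;
    wake = null;
    if (resume) resume();
  };

  return {
    push(item: T) {
      buffered.push(item);
      notify();
    },
    close() {
      closed = true;
      notify();
    },
    async *[Symbol.asyncIterator]() {
      while (true) {
        if (buffered.length > 0) {
          yield buffered.shift() as T; // drain buffered items before checking closed
        } else if (closed) {
          return;
        } else {
          await new Promise<void>((resolve) => {
            wake = () => resolve();
          });
        }
      }
    },
  };
}

// Stand-in consumer; in the demo, query() would play this role.
async function collect<T>(source: AsyncIterable<T>): Promise<T[]> {
  const items: T[] = [];
  for await (const item of source) items.push(item);
  return items;
}
```

Call `push()` from the socket's message handler and `close()` when the socket closes.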

**Richer answer types.** `AskUserQuestion` tops out at 4 options per question and labels are short strings. For sliders, color pickers, or multi-field forms, define a [custom tool](https://platform.claude.com/docs/en/agent-sdk/custom-tools) whose input schema matches what your UI collects. The round-trip pattern (server waits on a promise, browser resolves it) is identical.
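
As an illustration, here is a sketch of just the handler for a hypothetical color-picker tool. It assumes the handler returns an MCP-style result (`content` blocks plus an optional `isError`). `ColorRequest`, `AskColor`, and `makePickColorHandler` are made-up names, and registering the tool with the SDK is left to the custom tool docs.

```ts
// Hypothetical tool input: what Claude wants the UI to show.
interface ColorRequest {
  title: string;
  initial: string; // e.g. "#7c3aed"
}

// Assumed MCP-style tool result.
interface ToolResult {
  content: { type: "text"; text: string }[];
  isError?: boolean;
}

// Shows the picker in the browser and resolves with the chosen value.
type AskColor = (request: ColorRequest) => Promise<string>;

function makePickColorHandler(askColor: AskColor) {
  return async (args: ColorRequest): Promise<ToolResult> => {
    const hex = await askColor(args); // waits here until the user answers
    // Browser input is untrusted, so accept only #rrggbb values.
    if (!/^#[0-9a-f]{6}$/i.test(hex)) {
      return { content: [{ type: "text", text: "Not a #rrggbb color" }], isError: true };
    }
    return { content: [{ type: "text", text: hex }] };
  };
}
```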

**Notify when Claude is waiting.** Add a [`PermissionRequest` hook](https://platform.claude.com/docs/en/agent-sdk/hooks#available-hooks) that fires a Slack message, push notification, or email whenever `canUseTool` is about to block. Useful if the branding flow runs async and the user isn't watching the tab.
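
A sketch of such a hook callback, assuming the hook input exposes `hook_event_name` and `tool_name` and that returning `{}` leaves the permission flow unchanged. `makeNotifyHook` and the `notify` parameter are hypothetical; plug in whichever Slack, push, or email client you use.

```ts
// Assumed subset of the hook input fields.
interface HookInputSubset {
  hook_event_name: string;
  tool_name?: string;
}

type Notify = (text: string) => Promise<void>; // your Slack/push/email sender

// Hypothetical factory for a PermissionRequest hook callback.
function makeNotifyHook(notify: Notify) {
  return async (input: HookInputSubset) => {
    if (input.hook_event_name === "PermissionRequest" && input.tool_name === "AskUserQuestion") {
      // Not awaited: a slow or failing notifier shouldn't delay the question.
      notify("Claude is waiting for your answer").catch((err) => {
        console.error("notify failed:", err);
      });
    }
    return {}; // no decision, so canUseTool still handles the request
  };
}
```

It would likely be registered as `hooks: { PermissionRequest: [{ hooks: [makeNotifyHook(notify)] }] }`; confirm that shape against the hooks docs.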

**Multi-select.** `AskUserQuestion` supports `multiSelect: true` per question, but this demo sends back only one label per pick. To support multi-select, change `pick()` to accumulate labels, add a "Done" button, and join the labels with `", "` in the answer value.
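
A minimal sketch of that selection logic, kept free of React so it is easy to test. `toggleLabel` and `toAnswer` are hypothetical helpers, and deselecting a card on a second click is an assumed UI behavior.

```ts
// Hypothetical: pick() would call this instead of sending right away.
// Returns a new array, so the result can go straight into React state.
function toggleLabel(selected: string[], label: string): string[] {
  return selected.includes(label)
    ? selected.filter((l) => l !== label) // assumption: a second click deselects
    : [...selected, label];
}

// Hypothetical: the "Done" button would send this string as the answer.
function toAnswer(selected: string[]): string {
  return selected.join(", ");
}

let selectedLabels: string[] = [];
for (const click of ["Playful", "Bold", "Minimal", "Bold"]) {
  selectedLabels = toggleLabel(selectedLabels, click);
}
console.log(toAnswer(selectedLabels)); // Playful, Minimal
```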

## See also

- [AskUserQuestion docs](https://platform.claude.com/docs/en/agent-sdk/user-input#option-previews-type-script)
- [Plan mode](https://platform.claude.com/docs/en/agent-sdk/permissions#plan-mode-plan)
